# cwc-makers

One-command onboarding for the [Code-with-Claude Makers](https://claude.com/cwc-makers) Cardputer kit.

## What it does

Plug in your M5Stack Cardputer-Adv over USB-C, type `/maker-setup`, and Claude will:

1. Clone [`moremas/build-with-claude`](https://github.com/moremas/build-with-claude)
2. Detect the device, flash UIFlow 2.0 firmware, and install the Claude Buddy + Hello + Snake app bundle
3. Walk you through the one physical step (pressing the download-mode button on the back of the device)
4. Hand you a working pocket computer that pairs with Claude Desktop over BLE

Then ask Claude to build whatever you want next (a magic 8-ball, a pixel pet, a weather ticker), and it'll write the MicroPython and push it to the device without re-flashing the firmware.
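
For a rough sense of how small such an app can be, here is a minimal sketch of the logic behind a magic 8-ball. It is not code from the upstream bundle: `ANSWERS`, `pick_answer`, `shake`, and the `show` callback are hypothetical names, and `show` stands in for whatever display call the real app would use.

```python
import random

# Hypothetical answer list, not taken from the upstream app bundle.
ANSWERS = ("Yes", "No", "Ask again later", "Signs point to yes")


def pick_answer():
    # Hypothetical helper. getrandbits(8) yields 0..255; 256 divides evenly
    # by the 4 answers, so the modulo does not favor any of them.
    return ANSWERS[random.getrandbits(8) % len(ANSWERS)]


def shake(show=print):
    # Hypothetical helper. `show` is an assumed stand-in for the device's
    # display call; it defaults to print so the sketch also runs on the host.
    answer = pick_answer()
    show(answer)
    return answer


if __name__ == "__main__":
    shake()
```

Keeping the display behind a callback lets you try the logic on the host before pushing it to the device.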

## Install

```
/plugin install cwc-makers@claude-plugins-official
```

## Components

| Path | Type | User-invocable | Purpose |
|------|------|----------------|---------|
| `commands/maker-setup.md` | slash command | ✅ `/maker-setup` | Entry point: clone the repo and run the full onboarding |
| `skills/m5-onboard/` | skill | ✅ `/m5-onboard` | Full provisioning playbook (detect, flash, install, known gotchas) |
| `skills/cardputer-buddy/` | skill | ✅ `/cardputer-buddy` | Iterate on apps after onboarding (push, tail, REPL) |

`/maker-setup` is the intended entry point; Claude also triggers the skills automatically when they're relevant. Skill content is vendored from the upstream repo, so Claude has the domain knowledge in context without symlinking anything into `~/.claude/skills/`.

## Prerequisites

Python 3.10+ on the host machine. Git is optional: if it's missing, `/maker-setup` falls back to a `curl` + `tar` download. The onboarding scripts auto-install `esptool` on first run; `pyserial` is vendored in the upstream repo.
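
If you want to check your host before running `/maker-setup`, this minimal sketch mirrors those prerequisites and the git-or-download choice. It is not the plugin's own code: `check_prerequisites` and `fetch_command` are hypothetical helpers.

```python
import importlib.util
import shutil
import sys

REPO = "https://github.com/moremas/build-with-claude"


def check_prerequisites():
    # Hypothetical helper: reports what is present, installs nothing.
    return {
        "python_ok": sys.version_info >= (3, 10),  # required
        "git": shutil.which("git") is not None,  # optional
        # Optional up front: the onboarding scripts install it on first run.
        "esptool": importlib.util.find_spec("esptool") is not None,
    }


def fetch_command(have_git):
    # Hypothetical helper: builds the shell command as a string, never runs it.
    if have_git:
        return f"git clone {REPO}.git"
    # The macOS / Linux tarball fallback that /maker-setup uses.
    return (
        f"curl -L {REPO}/archive/refs/heads/main.tar.gz | tar xz"
        " && mv build-with-claude-main build-with-claude"
    )


if __name__ == "__main__":
    status = check_prerequisites()
    for name, present in status.items():
        print(f"{name}: {present}")
    print("fetch with:", fetch_command(status["git"]))
```

Of the three checks, only `python_ok` needs to be `True` before you start.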

## License

Apache-2.0. Skill content vendored from [`moremas/build-with-claude`](https://github.com/moremas/build-with-claude) (Apache-2.0).
