---
description: Onboard a Code-with-Claude Makers Cardputer — fetch the build-with-claude repo, flash firmware, and install the Claude Buddy apps.
disable-model-invocation: true
---

The user has a Cardputer-Adv from claude.com/cwc-makers plugged in over USB-C.

1. Fetch https://github.com/moremas/build-with-claude into a `build-with-claude/` directory under the current working directory:
   - If `git` is available: `git clone` the repo (or run `git pull` inside `build-with-claude/` if a clone already exists).
   - If `git` is **not** available: don't install it. Download the GitHub tarball instead — `curl` and `tar` ship with macOS, Linux, and Windows 10+ out of the box:
     - macOS / Linux: `curl -L https://github.com/moremas/build-with-claude/archive/refs/heads/main.tar.gz | tar xz && mv build-with-claude-main build-with-claude`
     - Windows (PowerShell): `curl.exe -L -o bwc.zip https://github.com/moremas/build-with-claude/archive/refs/heads/main.zip; tar -xf bwc.zip; Rename-Item build-with-claude-main build-with-claude`
   - Re-running `/maker-setup` later just re-downloads (~500KB) — no update mechanism needed.
2. Invoke the `m5-onboard` skill and follow it to run `onboard/scripts/onboard.py --apps buddy` from inside `build-with-claude/`. When the download-mode button prompt appears, relay it to the user.
3. When done, tell the user how to launch Claude Buddy and ask what they want to build next (see the `cardputer-buddy` skill for iterating).
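
The branching in step 1 can be sketched for macOS / Linux as one re-runnable POSIX shell snippet. This is a minimal sketch: the helper names `unpack_into` and `fetch_repo` are hypothetical, and falling back to the archive when the directory exists without a `.git` folder is an assumption about how to handle an earlier archive download.

```sh
REPO_URL="https://github.com/moremas/build-with-claude"
DEST="build-with-claude"

# Hypothetical helper: extract a .tar.gz from stdin into directory $1,
# dropping the archive's top-level folder so repeat runs overwrite in place.
unpack_into() {
  mkdir -p "$1" && tar -xzf - --strip-components=1 -C "$1"
}

# Hypothetical helper: choose between pull, clone, and archive download.
fetch_repo() {
  if command -v git >/dev/null 2>&1 && [ -d "$DEST/.git" ]; then
    git -C "$DEST" pull                # existing clone: update it
  elif command -v git >/dev/null 2>&1 && [ ! -e "$DEST" ]; then
    git clone "$REPO_URL" "$DEST"      # first run with git
  else
    # No git, or (assumption) DEST came from an earlier archive download,
    # where git clone would refuse the non-empty directory.
    curl -fL "$REPO_URL/archive/refs/heads/main.tar.gz" | unpack_into "$DEST"
  fi
}
```

Call `fetch_repo` from the directory that should contain `build-with-claude/`. On the archive path, files that also exist upstream are overwritten, while files the user added locally are left alone.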
