---
name: cardputer-buddy
description: Iterate on the Cardputer-Adv MicroPython app bundle (Claude Buddy, Snake, Hello) after the device is already provisioned via m5-onboard. Use when the user wants to add a new app, push a single changed .py without re-flashing, watch device serial logs, or run a one-shot REPL command. Trigger on "add an app", "push to the cardputer", "tail the device", "run on the device", or follow-up work after /maker-setup.
---

# Cardputer Buddy app bundle

The `buddy/` directory in the local `build-with-claude` clone is the MicroPython payload that `m5-onboard` installs onto `/flash/`. Work from the root of that clone; the command paths in this skill are relative to it.

## Device layout

```
/flash/
├── main.py              launcher menu (replaces UIFlow's boot flow)
├── buddy_*.py           shared libs (BLE, UI, state, protocol, chars)
├── burst_frames.py      sprite frames
└── apps/
    ├── claude_buddy.py  BLE client → Claude Desktop's Hardware Buddy
    ├── hello_cardputer.py
    └── snake.py
```

`main.py` scans `/flash/apps/` at boot and lists every `.py` file as a menu entry. Drop a file into `buddy/device/apps/`, push it, and it appears on the next boot.
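
A minimal sketch of that scan, useful for predicting what the menu will show. The `discover_apps` name is hypothetical.

```python
import os

APPS_DIR = "/flash/apps"


def discover_apps(apps_dir=APPS_DIR):
    """Hypothetical helper: one menu entry per .py file in apps_dir."""
    return [f for f in os.listdir(apps_dir) if f.endswith(".py")]
```

Because every `.py` counts, a helper module placed in `apps/` would also show up in the menu. Shared code fits better alongside the `buddy_*.py` libs.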

## Adding an app

Crib from `buddy/device/apps/hello_cardputer.py`, the smallest example of the keyboard polling, font, and exit conventions. Then push without re-flashing:

```bash
python3 onboard/scripts/install_apps.py --port <PORT> --src buddy
```

`<PORT>` is the serial port `detect.py` reported on its last run (e.g. `/dev/cu.usbmodem1101`, `/dev/ttyACM0`, `COM3`).
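
A rough sketch of the poll, draw, exit shape a new app might take. `run`, `read_key`, `draw`, and `EXIT_KEY` are all hypothetical placeholders, not device APIs; take the real keyboard, font, and exit calls from `hello_cardputer.py`.

```python
import time

EXIT_KEY = "q"  # hypothetical; use the exit convention from hello_cardputer.py


def run(read_key, draw, poll_s=0.02):
    """Echo typed keys until EXIT_KEY is pressed, then return the text.

    read_key: hypothetical non-blocking callable, returns a char or None.
    draw: hypothetical callable that renders a string.
    """
    typed = ""
    draw(typed)  # initial frame
    while True:
        key = read_key()
        if key is None:
            time.sleep(poll_s)  # nothing pressed: wait before polling again
            continue
        if key == EXIT_KEY:
            return typed  # leave the loop without drawing the exit key
        typed += key
        draw(typed)  # redraw only when the text changes


if __name__ == "__main__":
    # Desktop dry run: scripted keys stand in for the keyboard, print for the screen.
    keys = iter(["h", None, "i", EXIT_KEY])
    run(lambda: next(keys), print)
```

Passing input and output in as callables lets the app logic run on the host before anything is pushed.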

## Dev loop tooling (`buddy/scripts/`)

```bash
# Push a subset of files over USB-serial
python3 buddy/scripts/push.py --port <PORT> --files apps/snake.py

# Watch device logs
python3 buddy/scripts/tail_serial.py --port <PORT>

# One-shot REPL exec
python3 buddy/scripts/repl_run.py --port <PORT> --script "import os; print(os.listdir('/flash'))"
```
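
The three scripts can be chained into one push, verify, tail cycle. This is a sketch of a hypothetical host-side wrapper that uses only the flags shown above. It follows the paths shown above: an app in `buddy/device/apps/` is pushed as `--files apps/snake.py` and sits at `/flash/apps/snake.py` on the device.

```python
import subprocess
import sys
from pathlib import PurePath


def dev_loop_commands(port, local_path):
    """Hypothetical helper: build the push, size-check, and tail commands."""
    # buddy/device/apps/x.py becomes --files apps/x.py.
    rel = PurePath(local_path).relative_to("buddy/device").as_posix()
    # Check the file at /flash/<rel>. Index 6 of os.stat is the size.
    check = "import os; print(os.stat({!r})[6])".format("/flash/" + rel)
    py = sys.executable
    return [
        [py, "buddy/scripts/push.py", "--port", port, "--files", rel],
        [py, "buddy/scripts/repl_run.py", "--port", port, "--script", check],
        [py, "buddy/scripts/tail_serial.py", "--port", port],
    ]


if __name__ == "__main__" and len(sys.argv) == 3:
    try:
        # One at a time, so only one process uses the serial port.
        for cmd in dev_loop_commands(sys.argv[1], sys.argv[2]):
            subprocess.run(cmd, check=True)  # raise on the first non-zero exit
    except KeyboardInterrupt:
        pass  # Ctrl-C ends the run quietly, typically during the log tail
```

Saved as `dev_loop.py` (hypothetical name) in the clone root, it would run as `python3 dev_loop.py <PORT> buddy/device/apps/snake.py`. Compare the printed size with the local file to confirm the push landed.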
