---
name: m5-onboard
description: End-to-end onboarding for a freshly-plugged-in M5Stack ESP32 device (Cardputer, Cardputer-Adv, Core, CoreS3, Stick) — detect on USB, flash UIFlow 2.0 firmware, and install the Claude Buddy MicroPython app bundle. Use whenever the user plugs in or wants to flash/provision/reset an M5Stack or ESP32 board, or says "m5-onboard go".
---

# M5Stack Onboarding

This skill automates the full cold-start workflow for an M5Stack ESP32 device: detect on USB, identify model, flash UIFlow 2.0, and push a MicroPython app bundle onto `/flash/` so the device boots into user software. The apps we ship (Claude Buddy, Snake, Hello) talk over BLE or USB. The workflow runs on macOS, Linux, and Windows; the skill was developed against an M5Stack Basic v2.6 (CH9102 bridge, ESP32-D0WDQ6-V3, 16 MB flash) and generalized to cover the rest of the Core family, with the Cardputer-Adv (ESP32-S3, native USB) as the current default target.

## Where the scripts live

This skill ships as part of the `cwc-makers` plugin for reference, but the executable scripts and the `buddy/` app bundle live in a local clone of https://github.com/moremas/build-with-claude (the `/maker-setup` command creates this clone). Run every `scripts/*.py` invocation below from inside that clone's `onboard/` directory so `--apps buddy` resolves to the sibling `buddy/device/` payload.


## When to use

Use this when a user plugs in an M5Stack device and wants it provisioned. The decision tree:

- **Fresh/unknown device** → run `onboard.py --apps buddy` end-to-end (detect → identify → flash → install apps). This is the default path.
- **Already-flashed device, user just wants apps installed/refreshed** → run `install_apps.py --src buddy` (or any `--src <path>` to a directory of `.py` files).
- **Flashed device, something feels broken** → run `smoke_test.py` (I2C + LCD + speaker + button check).
- **User wants to know what's on the bus / what the device can do** → `smoke_test.py`.

If multiple devices are plugged in, ask which port to target — don't guess. If the user is provisioning a device they previously worked with (e.g. "same thing as last time" or "another Buddy"), default to `--apps buddy` unless they say otherwise.

### Which variant to assume

The rig this skill runs on overwhelmingly provisions **Cardputer-Adv** boards, so `onboard.py` defaults to `--variant cardputer-adv`. In practice that means:

- If the user says nothing about the model, go with the default. They're almost certainly holding a Cardputer-Adv.
- If the user says "Cardputer" (no "Adv"), ask — the two models share a form factor but take different firmware images, and flashing the wrong one boot-loops the device.
- If the user names any other board ("Core2", "CoreS3", "Basic", "Fire"), pass the matching `--variant` explicitly — the default won't apply.
- Cardputer and Cardputer-Adv both use the ESP32-S3, and `detect.py` can't tell them apart before UIFlow is flashed (same native USB-JTAG VID, no pre-flash I2C probe). So this is a user-intent question, not a hardware-fingerprint one.

## The workflow

The main orchestrator is `scripts/onboard.py`. It drives the sub-scripts in order and handles the handoffs between them (waiting for reboots, capturing MAC, reporting progress). Prefer calling it directly over stitching the sub-scripts yourself unless the user asks for a partial run.

The default provisioning command (fresh Cardputer-Adv, install the buddy bundle):

```
python3 scripts/onboard.py --apps buddy
```

**How to invoke this from Claude Code's Bash tool.** Do NOT call `onboard.py` as a foreground Bash command. The Bash tool captures output and does not stream it back to the assistant until the command exits — and this command runs 2–3 minutes. That silence looks identical to a hang, and the assistant will usually give up before the button-dance prompt ever reaches the user. Instead, always run with `run_in_background: true`, `tee` to a log file, and then use the Monitor tool (or periodic `tail` via Read) to surface stage banners, heartbeats, and prompts to the user in real time. `2>&1` is not the fix — all progress already writes to stderr, which a terminal shows fine. The fix is streaming semantics, not redirection. The pattern that works:

```
# Launch (background, tee log):
python3 scripts/onboard.py --apps buddy 2>&1 | tee /tmp/m5-onboard.log

# Monitor (surfaces key events without drowning in byte-progress spam):
tail -f /tmp/m5-onboard.log | grep -E --line-buffered \
  "^====|heartbeat|Heads up|Enter download mode|download mode!|rebooted into UIFlow|Manual reset|DONE|ERROR|Error|Traceback|FAIL|failed|No USB|not detected|Attempt [0-9]|Device already in download|Download mode port|Post-flash port|Waiting for device"
```

### Relaying physical steps to the user (REQUIRED)

The flash stage **cannot proceed without a manual button press** on native-USB boards — there is no software path. When the monitored log shows `Enter download mode` (or the script appears to wait at the FLASH stage), you MUST stop and tell the user to do the following on the **back of the Cardputer**, in your own words, before continuing:

1. Press and **hold** the **G0** button
2. While still holding G0, briefly press and release the **RST** button
3. Keep holding G0 for about one more second, then release it
4. The screen should go fully dark — that means download mode is active

If the device reboots into UIFlow instead of going dark, tell the user G0 was released too early and to try again holding it longer. Do not move on, retry the script, or attempt a software workaround until the user confirms the screen is dark — the flash will not start otherwise. The same applies to any later `Manual reset` prompt: relay the physical step and wait for the user.
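
The stop-and-relay rule can be sketched as a check on each log line. `physical_step` is a hypothetical helper; the trigger strings come from the monitor pattern, and matching them as plain substrings is an assumption about the log format.

```python
from typing import Optional

ENTER_DOWNLOAD = (
    "Hold G0, tap RST, keep holding G0 for about one more second, "
    "then release. The screen should go fully dark."
)
RETRY_DOWNLOAD = "G0 was released too early. Try again and hold it longer."


def physical_step(log_line: str) -> Optional[str]:
    """Hypothetical helper: text to relay to the user, or None to keep watching."""
    # Assumption: the log contains these phrases verbatim.
    if "rebooted into UIFlow" in log_line:
        return RETRY_DOWNLOAD
    if "Enter download mode" in log_line:
        return ENTER_DOWNLOAD
    if "Manual reset" in log_line:
        return log_line.strip()  # relay the script's own wording
    return None
```

Any non-`None` result means stop, relay the text, and wait for the user's confirmation.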

Users running `onboard.py` directly in their own terminal (not via Claude Code) will see all output live — no changes needed there.

If `--port` is omitted, `detect.py` picks the most likely candidate across all three OSes: native-USB ESP32-S3 (`/dev/cu.usbmodem*` on macOS, `/dev/ttyACM*` on Linux, `COMx` on Windows), or a CH9102/CP210x UART bridge on older boards. Bluetooth-serial ports are filtered out. If multiple candidates are present, it asks.
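
A rough sketch of that selection, assuming it keys on USB vendor ID (the IDs are the ones listed under Stages). `Port` and `choose_port` are hypothetical stand-ins, not `detect.py`'s actual code; `Port` mirrors the `device` and `vid` attributes pyserial reports for each port.

```python
from typing import Iterable, NamedTuple, Optional


class Port(NamedTuple):
    """Hypothetical stand-in for a pyserial port entry."""
    device: str
    vid: Optional[int]  # None for non-USB ports such as Bluetooth serial


NATIVE_USB_VID = 0x303A                 # ESP32-S3 native USB
BRIDGE_VIDS = {0x1A86, 0x10C4, 0x0403}  # CH9102, CP210x, FTDI


def choose_port(ports: Iterable[Port]) -> Optional[str]:
    """Return the only candidate port, or None when the user must pick."""
    found = [p for p in ports if p.vid == NATIVE_USB_VID or p.vid in BRIDGE_VIDS]
    if not found:
        raise LookupError("no supported USB serial device found")
    return found[0].device if len(found) == 1 else None
```

With pyserial importable, the result of `serial.tools.list_ports.comports()` can be passed in directly.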

The shorthand `--apps buddy` resolves to the `buddy/device/` directory in the clone (custom launcher + Hello + Claude Buddy BLE client + Snake). Any other `--apps` value is treated as a filesystem path.

To skip re-flashing and just push (or refresh) the apps onto an already-provisioned device:

```
python3 scripts/install_apps.py --port <PORT> --src buddy
```

Where `<PORT>` is whatever `detect.py` printed on the last full run — for example `/dev/cu.usbmodem1101`, `/dev/ttyACM0`, or `COM3`.
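
To preview what a given `--src` directory would push, here is a minimal sketch of the layout rules described under Stages. `plan_upload` is a hypothetical helper, not a function in `install_apps.py`.

```python
from pathlib import Path
from typing import Dict, Tuple


def plan_upload(src_dir: str) -> Tuple[Dict[Path, str], bool]:
    """Hypothetical helper: map local files to device paths.

    The flag is True when the bundle ships a root main.py, the case
    where boot_option=2 gets written.
    """
    src = Path(src_dir)
    plan = {p: f"/flash/{p.name}" for p in sorted(src.glob("*.py"))}
    plan.update({p: f"/flash/apps/{p.name}" for p in sorted(src.glob("apps/*.py"))})
    return plan, (src / "main.py").is_file()
```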

### Stages

1. **Detect** (`detect.py`) — enumerate serial ports, filter to USB-UART bridges (CH9102 vendor `0x1A86`, Silabs CP210x `0x10C4`, FTDI `0x0403`) or the ESP32-S3 native USB-JTAG interface (`0x303A`). Probe with esptool to confirm the chip. Port names differ per OS (`/dev/cu.usbmodem*` on macOS, `/dev/ttyACM*`/`ttyUSB*` on Linux, `COMx` on Windows) but pyserial abstracts that.
2. **Identify** (`detect.py`) — alongside port discovery, `detect.py` reads the factory-test partition signature and/or scans I2C once UIFlow is on, and cross-references `references/hardware_signatures.md` to suggest the right firmware variant (Basic-16MB, Core2, CoreS3, Cardputer-Adv, etc.). User-facing variant choice happens via `onboard.py --variant`; there is no separate `detect.py --identify` flag.
3. **Fetch firmware** (`fetch_firmware.py`) — query the M5Burner manifest API and download the appropriate UIFlow 2.0 binary into the system temp dir. Cached between runs — safe to clear the cache anytime, it just re-downloads.
4. **Flash** (`flash.py`) — `esptool write_flash 0x0 <image>` at **460800 baud** for UART bridges, `--no-stub` at 115200 baud for native-USB S3 devices. 921600 fails intermittently on the CH9102 bridge — do not increase it. Native-USB flash can intermittently throw `Lost connection, retrying` mid-erase; esptool recovers. The post-flash `watchdog-reset` teardown step can fail even when the flash itself succeeded — `flash.py` parses esptool's stdout, treats that specific failure pattern as non-fatal when `Hash of data verified` appeared, and `onboard.py` falls back to `flash.native_reset()` and then manual-RESET coaching if needed.
5. **Install apps** (optional, `install_apps.py`) — paste-mode REPL upload of every `.py` from a source directory into `/flash/`, then reboot via `repl_reset` (DTR/RTS is a no-op on native USB — don't reach for it). Source layout: root `*.py` → `/flash/`, `apps/*.py` → `/flash/apps/` (UIFlow's stock launcher scans that). When the bundle ships a root `main.py`, `install_apps.py` also sets NVS `boot_option=2` so UIFlow's own launcher doesn't run and our `main.py` takes over the boot flow — critical for BLE-using apps on ESP32-S3 (see gotchas below).
6. **Smoke test** (optional, `smoke_test.py`) — I2C scan, LCD test pattern, speaker beep, button read.
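
The flash stage's two decisions (which esptool arguments to use, and when a non-zero exit still counts as success) can be sketched as follows. Both function names are hypothetical.

```python
import sys
from typing import List


def flash_argv(port: str, image: str, native_usb: bool) -> List[str]:
    """Hypothetical helper: build the esptool command line."""
    argv = [sys.executable, "-m", "esptool", "--port", port]
    if native_usb:
        argv += ["--baud", "115200", "--no-stub"]
    else:
        argv += ["--baud", "460800"]  # never 921600 on the CH9102
    return argv + ["write_flash", "0x0", image]


def flash_succeeded(returncode: int, stdout: str, watchdog_reset_failed: bool) -> bool:
    """Hypothetical helper: tolerate a teardown failure after a verified write."""
    if returncode == 0:
        return True
    return watchdog_reset_failed and "Hash of data verified" in stdout
```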

## Critical gotchas (baked into the scripts — do not second-guess)

These are things the scripts already handle correctly but which you should not override if the user asks you to "just run esptool manually" or similar:

- **Native-USB ESP32-S3 boards (Cardputer, Cardputer-Adv, CoreS3) require a physical BtnG0+BtnRST dance to enter download mode.** There is no software path. The chip has no DTR/RTS bridge, so nothing esptool or pyserial can do will put it into the ROM bootloader — the user has to hold GPIO0 low across a reset pulse with the hardware buttons. On Cardputer-Adv specifically both buttons (BtnG0 and BtnRST) are on the **back of the device** — small, flush-mounted, often easiest to press with a fingernail. `onboard.py:_wait_for_download_port` prompts for this at runtime during FLASH: *press and HOLD BtnG0, briefly press BtnRST, release BtnRST first, keep holding BtnG0 for ~1 more second, release BtnG0, screen should be fully dark.* If the device reboots back into UIFlow instead, BtnG0 was released too early — the coaching retries and tells the user to hold it longer. Do NOT try to automate this with `esptool --before default_reset` or pyserial's DTR/RTS; both are no-ops on native USB (the pins aren't wired to EN), and adding them just hides the real prompt.
- **Do not unplug the device during FLASH.** Especially on native USB. A mid-flash disconnect leaves the internal flash in an inconsistent state. Mask ROM is usually reachable afterwards (press BtnG0 alone on the back, or do the full BtnG0+BtnRST dance), so the recovery is just to re-run `m5-onboard go` — it's idempotent and will re-enter download mode, re-flash, re-push apps. Don't panic and don't start opening the case; the mask ROM is in silicon and survives a corrupted flash as long as the USB PHY is intact.
- **Baud rate is 460800 on UART bridges, 115200 with `--no-stub` on native USB.** Not 921600 on either. The CH9102 bridge loses sync on `erase_flash` at 921600 (observed, not theoretical). On native USB, the path that loads the stub and bumps the baud rate produces "Lost connection" mid-flash; 115200 with no stub is counterintuitively faster end-to-end because it avoids those failed attempts.
- **NVS writes must use `set_str`, not `set_blob`** *(relevant to `install_apps.py`'s `boot_option` setter).* UIFlow's startup calls `nvs.get_str()` and ESP-IDF tags blob and string entries separately. A blob-tagged key returns `ESP_ERR_NVS_NOT_FOUND` to `get_str`, and the device boot-loops. If a prior attempt wrote a blob, call `nvs.erase_key(name)` before `set_str`.
- **REPL multi-line blocks need paste mode.** Sending `try:`/`except:` line-by-line makes the REPL accumulate indentation forever. Use Ctrl-E to enter paste mode, send the block, Ctrl-D to execute. `mpy_repl.py` wraps this.
- **Hard reset is DTR=False, RTS=True, 100ms, RTS=False — but only on UART-bridge devices.** On native-USB ESP32-S3 boards the DTR/RTS lines aren't wired to EN/GPIO0, so that pulse is a silent no-op. Use `mpy_repl.repl_reset()` (sends `machine.reset()` through the REPL) for post-install reboots on those devices — `install_apps.py` already does this. If you bypass `install_apps.py` and stitch your own flow, don't reach for DTR/RTS on a usbmodem port and expect a reboot; files will be on disk but the old code will still be running. That regression bit us once.
- **The idle heap-debug loop is normal.** UIFlow 2.0 prints asyncio diagnostics while waiting at the pairing screen. Don't interpret it as a hang.
- **Cardputer-Adv (ESP32-S3) BLE peripherals require NVS `boot_option=2` + a custom `main.py`.** UIFlow's default `boot_option=1` starts a background Flow-pairing BLE advertise that wedges the NimBLE controller — subsequent `gap_advertise(adv_data=...)` calls from user code hit OSError(-519) "Memory Capacity Exceeded" regardless of payload shape, and the device ends up advertising with empty AD fields that iOS and the desktop Claude Buddy app filter out. The bundle's `main.py` lives at `/flash/` and takes over the boot flow (showing a simple menu over `/flash/apps/`), never touches BLE itself, and leaves the controller pristine for whichever app the user picks. `install_apps.py` now sets `boot_option=2` automatically when the bundle ships a root `main.py` — don't regress that behavior.
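
The NVS, paste-mode, and reset gotchas fit together roughly like this. It is a sketch, not `mpy_repl.py`: the function names and the per-line delay are assumptions, `ser` is assumed to be an open pyserial port, and `set_str` is assumed to come from the UIFlow build as described above. Take real namespaces, keys, and types from `references/uiflow2_nvs.md`.

```python
import time

CTRL_C, CTRL_D, CTRL_E = b"\x03", b"\x04", b"\x05"


def paste_exec(ser, code: str) -> None:
    """Hypothetical helper: run a multi-line block via REPL paste mode."""
    ser.write(CTRL_C)  # interrupt whatever is running
    ser.write(CTRL_E)  # enter paste mode (no auto-indent)
    for line in code.splitlines():
        ser.write(line.encode() + b"\r")
        time.sleep(0.01)  # assumed pacing so the device keeps up
    ser.write(CTRL_D)  # execute the pasted block


def nvs_str_snippet(namespace: str, key: str, value: str) -> str:
    """Hypothetical helper: device-side code that rewrites a key as a string."""
    return "\n".join([
        "import esp32",
        f"nvs = esp32.NVS({namespace!r})",
        "try:",
        f"    nvs.erase_key({key!r})",  # clear any stale blob-tagged entry
        "except OSError:",
        "    pass",                     # key was not present
        f"nvs.set_str({key!r}, {value!r})",  # assumption: UIFlow provides set_str
        "nvs.commit()",
    ])


def reboot(ser, native_usb: bool) -> None:
    """Hypothetical helper: pick the reset path that works for the board."""
    if native_usb:
        paste_exec(ser, "import machine\nmachine.reset()")
    else:
        ser.dtr = False
        ser.rts = True
        time.sleep(0.1)
        ser.rts = False
```

The NVS snippet contains a `try:`/`except:`, so it has to go through `paste_exec` rather than being sent line by line.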

## After provisioning (what the user sees on the device)

Once `m5-onboard go` finishes at the `DONE` banner, the device is ready to use on its own:

- **Power.** Slide the switch on the right edge of the Cardputer-Adv to turn it on. Same switch turns it off. The board runs off its internal LiPo when unplugged; USB-C charges it.
- **Boot.** A short boot log scrolls, then the launcher menu appears automatically. The menu lists every `.py` in `/flash/apps/` plus the top-level `/flash/*.py` entries.
- **Navigation.** Arrow keys (or the keyboard's trackpoint-style cursor keys) scroll the menu; Enter launches the highlighted app; ESC returns to the launcher from inside an app.
- **Event WiFi auto-connect.** The bundle's `main.py` connects to a hard-coded event WiFi (SSID `cardputer`) on every boot and shows the result on the LCD before the launcher menu appears. Credentials live in `buddy/device/wifi_event.py`; the connect is best-effort and the launcher always continues even if the connect fails. If you're using this bundle outside the event, edit `wifi_event.py` or remove the `_connect_wifi_with_splash()` call from `main.py`.
- **Claude Buddy over BLE.** First time only: in Claude Desktop, **Help → Troubleshooting → Enable Developer Tools** (one-time, persists across launches). Then **Developer menu → Hardware Buddy → Connect**. BLE works regardless of the WiFi state — the link to Claude.app is local.
- **Getting back to UIFlow.** The buddy bundle ships only a `main.py` at `/flash/` (no replacement `boot.py`), so the stock UIFlow `boot.py` is never touched and there's no `boot_uiflow.py` backup to restore. Revert by removing our `main.py` from the device REPL: `os.remove('/flash/main.py')` followed by `machine.reset()`. UIFlow's stock launcher takes over on the next boot. To start completely fresh including the firmware, re-run the skill without `--apps`.
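
A small sketch of the revert step that is safe to run twice. `remove_launcher` is a hypothetical helper meant for the device REPL; send it in paste mode, since it is a multi-line block.

```python
import os


def remove_launcher(path="/flash/main.py"):
    """Hypothetical helper: delete the custom launcher, True if it was removed."""
    try:
        os.remove(path)
    except OSError:
        return False  # already gone, or not removable
    return True
```

On the device, call `remove_launcher()` and then `import machine; machine.reset()`.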

## Files

- `scripts/onboard.py`: main orchestrator
- `scripts/detect.py`: port discovery + chip ID
- `scripts/fetch_firmware.py`: M5Burner API + download
- `scripts/flash.py`: esptool wrapper
- `scripts/install_apps.py`: push a directory of `.py` files into `/flash/` via paste-mode REPL; if the bundle ships its own `boot.py`, backs up the stock one as `boot_uiflow.py` before overwriting (the buddy bundle doesn't); also writes the `boot_option` NVS key when the bundle ships a root `main.py`
- `scripts/smoke_test.py`: I2C + LCD + speaker + buttons
- `scripts/mpy_repl.py`: shared serial/REPL helpers (paste mode, hard reset, boot-log capture)
- `references/hardware_signatures.md`: chip + I2C fingerprints → model → firmware
- `references/uiflow2_nvs.md`: NVS key reference with types and failure modes

## Dependencies

- `pyserial` — vendored at `onboard/scripts/vendor/serial/` (pinned 3.5, BSD-3-Clause).
- `esptool` — pip dependency, declared in `requirements.txt`. Importable check happens via `importlib.util.find_spec("esptool")`; binary backstop search covers `~/Library/Python/*/bin/` on macOS, `~/.local/bin/` on Linux, `%APPDATA%\Python\Python3XX\Scripts\` on Windows.

`onboard.py` runs a preflight check at startup: if `esptool` (or, in the rare prune-vendor case, `pyserial`) is missing, it lists what's needed and asks the user whether to install now. On `Y` (or Enter) it runs `python -m pip install --user <missing>` in the current interpreter, then verifies. Inside a venv the `--user` flag is dropped so the install lands in the venv's site-packages. Non-interactive callers (piped stdin) get a manual-install hint instead of a prompt.
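
A minimal sketch of that preflight, assuming venv detection via `sys.prefix` and verification in a fresh interpreter. The function names and prompt wording are hypothetical, not `onboard.py`'s own.

```python
import importlib.util
import subprocess
import sys
from typing import Dict, List, Optional

REQUIRED = {"esptool": "esptool", "serial": "pyserial"}  # import name -> pip name


def pip_command(packages: List[str], in_venv: Optional[bool] = None) -> List[str]:
    """Hypothetical helper: pip argv, with --user only outside a venv."""
    if in_venv is None:
        in_venv = sys.prefix != sys.base_prefix  # assumed venv check
    cmd = [sys.executable, "-m", "pip", "install"]
    return cmd + ([] if in_venv else ["--user"]) + packages


def preflight(required: Dict[str, str] = REQUIRED) -> bool:
    """Hypothetical helper: True once every required module is importable."""
    missing = {m: p for m, p in required.items() if importlib.util.find_spec(m) is None}
    if not missing:
        return True
    cmd = pip_command(list(missing.values()))
    if not sys.stdin.isatty():  # piped stdin or CI: hint instead of prompt
        print("Install manually:", " ".join(cmd), file=sys.stderr)
        return False
    answer = input(f"Install {', '.join(missing.values())} now? [Y/n] ")
    if answer.strip().lower() not in ("", "y"):
        return False
    subprocess.run(cmd, check=True)
    # A fresh interpreter picks up a user-site dir that pip just created.
    return all(
        subprocess.run([sys.executable, "-c", f"import {m}"]).returncode == 0
        for m in missing
    )
```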

Python itself has to exist before this skill can do anything — you can't bootstrap an interpreter from inside one. `git` is **not** required — the `/maker-setup` command falls back to downloading the GitHub tarball with `curl`+`tar` (both pre-installed on macOS, Linux, and Windows 10+) when `git --version` fails. Claude's responsible for detecting Python and installing it if missing *before* running any `scripts/*.py` invocation. Detection is just running `python3 --version` / `python --version` — if it fails, Claude fetches Python with the host's native package manager before anything else.

**Per-OS Python bootstrap (Claude's responsibility if missing):**

- **Windows** — `winget install -e --id Python.Python.3.13 --silent --accept-source-agreements --accept-package-agreements`. Takes ~30 seconds, no UI, gets PATH right. If the current shell can't see `python` afterwards, tell the user to close and reopen the terminal (Windows updates PATH only on new shells).
- **macOS** — Python 3 is usually pre-installed as `/usr/bin/python3` on any current macOS (shipped by Apple). If for some reason it isn't, `brew install python@3.13` via Homebrew is the go-to; if Homebrew itself is missing, offer to install it via `/bin/bash -c "$(curl -fsSL https://raw.githubusercontent.com/Homebrew/install/HEAD/install.sh)"` (but only if the user confirms — Homebrew is a larger commitment than winget).
- **Linux** — use the distro package manager. Debian/Ubuntu: `sudo apt-get update && sudo apt-get install -y python3 python3-pip`. Fedora: `sudo dnf install -y python3 python3-pip`. Arch: `sudo pacman -S --noconfirm python python-pip`. You may need to sudo and should surface the password prompt to the user if needed.

**pyserial — bundled with the skill:**

A pinned `pyserial 3.5` ships under `scripts/vendor/` (BSD-3-Clause, Apache-compatible). Every script that imports `serial` calls `vendor_path.ensure_on_syspath()` before the first third-party import. That call prepends `scripts/vendor/` to `sys.path`, so the vendored copy wins over whatever the user has installed system-wide. Net effect: port enumeration and REPL I/O work on a fresh clone with no pip step. ~500 KB, pure Python, same tree on macOS / Linux / Windows.
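
One plausible shape for that step, as a sketch: `prepend_vendor_dir` is a hypothetical name, and the real `vendor_path.ensure_on_syspath()` may differ.

```python
import sys
from pathlib import Path


def prepend_vendor_dir(scripts_dir: str) -> bool:
    """Hypothetical helper: put <scripts_dir>/vendor first on sys.path."""
    vendor = Path(scripts_dir).resolve() / "vendor"
    if not vendor.is_dir():
        return False  # vendor tree was pruned; fall back to pip's pyserial
    entry = str(vendor)
    if entry in sys.path:
        sys.path.remove(entry)  # avoid a duplicate entry on repeat calls
    sys.path.insert(0, entry)
    return True
```

Order matters: once `serial` has been imported it is cached in `sys.modules`, so changing `sys.path` afterwards has no effect on it.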

**esptool — pip dependency, auto-installed on first run:**

`esptool` is GPLv2+ and is intentionally **not** vendored — keeping the repository cleanly Apache-2.0 means the GPL bits live in the user's pip-managed environment, not in the tree. The skill's preflight checks for an importable `esptool` and, if missing, prompts to install it (`python -m pip install --user esptool` — `--user` dropped inside a venv so it lands in site-packages). For subprocess calls we use `[sys.executable, "-m", "esptool", ...]`; the subprocess inherits user-site so the pip-installed module imports cleanly. `requirements.txt` declares this for explicit setup; the prompt path is the default for first-time attendees who haven't run pip yet.

Non-interactive callers (piped stdin, CI) skip the prompt and get a `python -m pip install --user esptool` hint instead.

**Fallback if someone prunes `scripts/vendor/`:**

The same preflight path also re-installs pyserial via pip if the vendor copy is gone. This handles the case where someone downloaded a source-only zip that excluded vendor, or manually trimmed the repo to save space.

**USB driver — Windows-specific, only for older boards:**

The CH9102 USB-UART driver is still a manual install on Windows — WCH doesn't publish a winget manifest. Only needed for UART-bridge boards (Basic, Fire, Core2, StickC). Native-USB ESP32-S3 boards (Cardputer, Cardputer-Adv, CoreS3) enumerate as composite USB-CDC devices using Windows' in-box drivers and need no extra install.

## Platform notes

The skill runs on macOS, Linux, and Windows. Non-obvious bits:

- **Port naming.** pyserial abstracts the lookup but what the user sees looks different per OS. Pass whichever form `detect.py` reports:
  - macOS: `/dev/cu.usbmodem1101` (native USB) or `/dev/cu.usbserial-XXXX` (CH9102)
  - Linux: `/dev/ttyACM0` (native USB) or `/dev/ttyUSB0` (UART bridge)
  - Windows: `COM3`, `COM4`, etc. (Device Manager → Ports if unsure)
- **Linux permissions — read this before blaming hardware.** On most distros, accessing `/dev/ttyUSB*` / `/dev/ttyACM*` without sudo requires group membership (`dialout` on Debian/Ubuntu/Arch, `uucp` on Fedora). Symptom: `detect.py` finds the port, but the flash step fails with `Permission denied` or `Could not open port`. Fix once, long-term:
  ```bash
  sudo usermod -aG dialout $USER
  # log out / log back in — group change only takes effect for new sessions
  ```
  `sudo python3 scripts/onboard.py ...` works as a one-off but adding the group membership is strictly better because pyserial's port-open in user mode succeeds cleanly from then on.
- **Windows PATH gotchas.** Python's `pip install --user esptool` lands the executable in `%APPDATA%\Python\Python3XX\Scripts\`. If that directory isn't on PATH, `pip` prints a warning and nothing else picks up the install. `detect.py` looks there directly as a backstop, so the skill still works even without PATH fixed. But if you're invoking esptool outside the skill (or hitting "esptool not found" errors from other tools), either:
  - Re-run the Python installer and tick "Add Python to PATH" (the install's default), OR
  - Add `%APPDATA%\Python\Python3XX\Scripts` to PATH via System Properties → Environment Variables, OR
  - Use `python -m esptool ...` which always works regardless of PATH.
- **Windows Store Python.** Newer Windows 11 machines may have Python pre-installed via Microsoft Store. It works but has quirky PATH behavior (lives under `%LOCALAPPDATA%\Packages\PythonSoftwareFoundation.Python.*\`). `detect.py` checks that location too. If you have the choice, the `winget install Python.Python.3.13` version is more predictable.
- **Bundle path resolution.** `install_apps.py`'s `--src buddy` shorthand resolves in this order:
  1. `$M5_BUDDY_DIR` if set — explicit override, always wins. Useful when you want to point at a fork or a customized bundle that isn't in this clone.
  2. The `buddy/device/` directory inside the clone, found by resolving `os.path.realpath(__file__)` and walking up from `install_apps.py`. Works for any clone location, including symlinked skill installs at `~/.claude/skills/m5-onboard/`.
  3. `~/Downloads/m5stack/buddy/device`.
  4. `~/Desktop/m5stack/buddy/device`.

  Most installs hit (2). Set `M5_BUDDY_DIR` only for the unusual case of pointing at a bundle outside this clone: `export M5_BUDDY_DIR=/path/to/buddy/device` (Unix) or `$env:M5_BUDDY_DIR="C:\path\to\buddy\device"` (PowerShell).
- **Firmware cache.** Downloaded firmware lands at `~/.cache/m5-onboard/` (or `$XDG_CACHE_HOME/m5-onboard/`), created at mode 0700 if missing. Cache files are MD5-verified at write time and re-verified on hit. Clearing the cache is safe; the next run re-downloads.
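
The bundle lookup order and the cache rules can be sketched together. All three function names are hypothetical, and where the expected MD5 comes from is left to the caller; this is an illustration of the rules above, not the scripts' code.

```python
import hashlib
import os
from pathlib import Path
from typing import Mapping, Optional


def resolve_buddy_dir(script: str, env: Mapping[str, str], home: Path) -> Optional[Path]:
    """Hypothetical helper: first match in the documented order, else None."""
    if env.get("M5_BUDDY_DIR"):
        return Path(env["M5_BUDDY_DIR"])  # explicit override always wins
    # realpath follows symlinks, so a symlinked install still finds its clone.
    walked = [p / "buddy" / "device" for p in Path(os.path.realpath(script)).parents]
    fallbacks = [home / d / "m5stack" / "buddy" / "device" for d in ("Downloads", "Desktop")]
    return next((c for c in walked + fallbacks if c.is_dir()), None)


def cache_dir(env: Mapping[str, str], home: Path) -> Path:
    """Hypothetical helper: locate the cache, creating it at 0700 if missing."""
    base = Path(env["XDG_CACHE_HOME"]) if env.get("XDG_CACHE_HOME") else home / ".cache"
    path = base / "m5-onboard"
    path.mkdir(mode=0o700, parents=True, exist_ok=True)
    return path


def cache_hit(image: Path, expected_md5: str) -> bool:
    """Hypothetical helper: a cached file counts only if its MD5 still matches."""
    if not image.is_file():
        return False
    return hashlib.md5(image.read_bytes()).hexdigest() == expected_md5.lower()
```

In a script these would be called with `os.environ` and `Path.home()`.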
